---
name: verify
description: Build the computer-use-demo image and drive the Streamlit UI headlessly to verify changes end-to-end.
---

# Verifying changes to this demo

The surface under test is the Streamlit app inside the container. Build the image from this directory, run it, and drive the UI with Playwright. `pytest`, `ruff`, and `pyright` are CI's job; passing them is not evidence that a change works end-to-end.

## Build and run

```sh
docker build . -t computer-use-demo:verify
docker rm -f cu-verify 2>/dev/null
docker run -d --name cu-verify \
  -e ANTHROPIC_API_KEY="$ANTHROPIC_API_KEY" -e WIDTH=1024 -e HEIGHT=768 \
  -p 18501:8501 -p 18080:8080 -p 16080:6080 computer-use-demo:verify
until curl -sf localhost:18501/_stcore/health >/dev/null; do sleep 1; done
```
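The `until` loop never exits if the container dies during startup. A minimal sketch of the same health poll with a deadline; `healthy`, `wait_until`, and the timeout values are hypothetical, not part of this repo:

```python
import http.client
import time
import urllib.request
from typing import Callable

# Bypass any HTTP proxy from the environment, since the target is localhost.
OPENER = urllib.request.build_opener(urllib.request.ProxyHandler({}))


def healthy(url: str) -> bool:
    """Hypothetical helper: True if url answers with HTTP 200."""
    try:
        with OPENER.open(url, timeout=5) as resp:
            return resp.status == 200
    except (OSError, http.client.HTTPException):
        # Refused, reset, timed out, or an HTTP error status: not ready yet.
        return False


def wait_until(check: Callable[[], bool], timeout: float = 120, interval: float = 1) -> bool:
    """Hypothetical helper: poll check until it passes or timeout (assumed 120 s) elapses."""
    deadline = time.monotonic() + timeout
    while not check():
        if time.monotonic() >= deadline:
            return False
        time.sleep(interval)
    return True
```

Call it as `wait_until(lambda: healthy("http://localhost:18501/_stcore/health"))`. On `False`, read `docker logs cu-verify` before retrying.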

A cold build takes several minutes (apt, LibreOffice, a pyenv Python compile). The `requirements.txt` layer is cached separately, so source-only changes rebuild in seconds.

To iterate without rebuilding, copy the sources over the ones baked into the image before the first browser session compiles the script:

```sh
docker cp computer_use_demo/. cu-verify:/home/computeruse/computer_use_demo/
```

Streamlit's file watcher does not notice `docker cp` replacements once a session has run. Recreate the container instead of running `docker restart`, which fails on a stale X lock (`tint2: could not open display`).
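The order that matters is remove, run, copy, and only then open a browser. A rough sketch of that cycle, assuming `ANTHROPIC_API_KEY` is exported and the working directory is this one; `refresh` and its `run` parameter are hypothetical names:

```python
import subprocess

NAME = "cu-verify"
IMAGE = "computer-use-demo:verify"


def refresh(run=subprocess.run) -> None:
    """Hypothetical helper: recreate the container, then overlay local sources."""
    # A missing container is fine on the first run, so ignore this exit status.
    run(["docker", "rm", "-f", NAME], check=False, capture_output=True)
    run(
        [
            "docker", "run", "-d", "--name", NAME,
            # No value given: docker copies the variable from this process's environment
            # (assumes it is exported), which keeps the key out of the argument list.
            "-e", "ANTHROPIC_API_KEY", "-e", "WIDTH=1024", "-e", "HEIGHT=768",
            "-p", "18501:8501", "-p", "18080:8080", "-p", "16080:6080",
            IMAGE,
        ],
        check=True,
    )
    # Copy before any browser session compiles the script.
    run(
        ["docker", "cp", "computer_use_demo/.", f"{NAME}:/home/computeruse/computer_use_demo/"],
        check=True,
    )
```

Call `refresh()` after each source edit, then wait for the health endpoint before driving the UI.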

## Drive the UI

Install Playwright in any venv (`pip install playwright && python -m playwright install chromium`), save the `drive.py` script below, and run it. It sets the model, picks a tool version, optionally sets the thinking mode, sends a prompt, and waits for the sampling loop to go idle. It then dumps the chat transcript and every HTTP exchange (request headers and JSON, response JSON), redacting auth headers in the exchange files.

```sh
THINKING=Adaptive python drive.py 18501 claude-sonnet-5 computer_toolset_20260801 \
  "Take a screenshot, then zoom in on the taskbar and list the icons." out/ 240
```

Pass `-` for the model or tool version to keep the default. `THINKING=Off|Adaptive|Extended` clicks the matching radio button in the sidebar. `TOKEN_EFFICIENT=1` ticks the token-efficient tools beta checkbox.

What to read afterwards:

- `out/chat.txt`: the rendered conversation, including `Tool Use: <name>` lines and any error box with its traceback.
- `out/exchange-NN.txt`: one file per API round trip. Check `tools`, `anthropic-beta`, and the `tool_use` / `tool_result` blocks here rather than trusting the chat rendering.
- `out/01-sidebar.png`, `out/02-chat.png`, `out/04-http-logs-expanded.png`: full-page screenshots. These are not redacted, so the last one may show auth headers.
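For a first pass over the exchange files, a sketch that reports the beta header and tool-block mentions per round trip. `summarize` is a hypothetical name, and it assumes headers render as `name: value` lines (the shape the redaction regex in `drive.py` expects):

```python
import re
from pathlib import Path

# Assumption: one header per line, optionally wrapped in backticks.
BETA = re.compile(r"(?im)^`?anthropic-beta: (.*?)`?$")


def summarize(outdir: str) -> list:
    """Hypothetical helper: one summary dict per exchange-NN.txt, in filename order."""
    rows = []
    for path in sorted(Path(outdir).glob("exchange-*.txt")):
        text = path.read_text(encoding="utf-8", errors="replace")
        beta = BETA.search(text)
        rows.append(
            {
                "file": path.name,
                "beta": beta.group(1) if beta else None,
                # \b keeps "tool_use_id" from being counted as "tool_use".
                "tool_use": len(re.findall(r"\btool_use\b", text)),
                "tool_result": len(re.findall(r"\btool_result\b", text)),
            }
        )
    return rows
```

The counts are word mentions, not parsed blocks, so use `summarize("out")` to pick which file to open rather than as proof.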

Useful probes: pairing an older model with a newer tool version (expect a clean 400 in the error box, not a crash), toggling Thinking to Off before the first message, and switching models mid-session.
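The first two probes can be scripted on top of `drive.py`. A minimal sketch; `run_probes`, the prompt, the output directories, and the 60-second wait are assumptions, and the older model name is left to the caller:

```python
import os
import subprocess
import sys

PROMPT = "Take a screenshot."  # assumed prompt; any short task works


def run_probes(older_model: str, run=subprocess.run) -> None:
    """Hypothetical helper: run drive.py once per probe, each into its own outdir."""
    probes = [
        # (model, tool version, outdir, extra environment)
        (older_model, "computer_toolset_20260801", "out/old-model", {}),
        ("-", "-", "out/thinking-off", {"THINKING": "Off"}),
    ]
    # Drop inherited toggles so each probe sets only what it names.
    base = {k: v for k, v in os.environ.items() if k not in ("THINKING", "TOKEN_EFFICIENT")}
    for model, tools, outdir, extra in probes:
        argv = [sys.executable, "drive.py", "18501", model, tools, PROMPT, outdir, "60"]
        run(argv, env={**base, **extra}, check=True)
```

Switching models mid-session is not covered, because `drive.py` sends a single prompt per session. A zero exit status only means the driver finished; read `out/old-model/chat.txt` for the 400.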

```python
"""drive.py <port> <model|-> <tool_version|-> <prompt> <outdir> [wait_secs]"""

import os
import re
import sys
import time
from pathlib import Path

from playwright.sync_api import sync_playwright

port, model, tool_version, prompt, outdir = sys.argv[1:6]
wait_secs = int(sys.argv[6]) if len(sys.argv) > 6 else 180
out = Path(outdir)
out.mkdir(parents=True, exist_ok=True)
# A selector list matches in DOM order, so `.first` returns the outermost match.
MAIN = "[data-testid='stMain'], section.main, [data-testid='stAppViewContainer']"


def log(msg: str) -> None:
    print(f"[{time.strftime('%H:%M:%S')}] {msg}", flush=True)


with sync_playwright() as p:
    browser = p.chromium.launch()
    page = browser.new_page(viewport={"width": 1400, "height": 1600})
    page.goto(f"http://localhost:{port}", wait_until="networkidle", timeout=120_000)
    page.wait_for_selector("text=Tool Versions", timeout=120_000)
    sidebar = page.locator("[data-testid='stSidebar']")

    model_input = page.get_by_label("Model", exact=True)
    if model != "-":
        model_input.fill(model)
        model_input.press("Enter")  # commits the text_input and fires on_change
        time.sleep(2)
    if tool_version != "-":
        sidebar.get_by_text(tool_version, exact=True).click()
        time.sleep(2)
    if thinking := os.environ.get("THINKING"):
        sidebar.get_by_text(thinking, exact=True).click()
        time.sleep(2)
    if os.environ.get("TOKEN_EFFICIENT"):
        sidebar.get_by_text("Enable token-efficient tools beta", exact=True).click()
        time.sleep(2)
    log(f"model={model_input.input_value()!r} tools={tool_version} thinking={thinking}")
    page.screenshot(path=str(out / "01-sidebar.png"), full_page=True)

    chat = page.locator("textarea[data-testid='stChatInputTextArea']")
    chat.fill(prompt)
    chat.press("Enter")
    log("prompt sent")

    # The status widget is present while the script (and so the sampling loop) runs.
    deadline = time.time() + wait_secs
    time.sleep(5)
    while time.time() < deadline:
        running = page.locator("[data-testid='stStatusWidget']").count() > 0
        msgs = page.locator("[data-testid='stChatMessage']").count()
        log(f"running={running} chat_messages={msgs}")
        if not running and msgs >= 2:
            time.sleep(4)
            if page.locator("[data-testid='stStatusWidget']").count() == 0:
                break
        time.sleep(5)

    page.screenshot(path=str(out / "02-chat.png"), full_page=True)
    (out / "chat.txt").write_text(page.locator(MAIN).first.inner_text(timeout=10_000))

    page.get_by_role("tab", name="HTTP Exchange Logs").click()
    time.sleep(3)
    expanders = page.locator("[data-testid='stExpander']")
    for i in range(expanders.count()):
        exp = expanders.nth(i)
        exp.locator("summary").click()
        time.sleep(1.5)
        txt = exp.inner_text(timeout=15_000)
        txt = re.sub(r"(?im)^(`?)(authorization|x-api-key): .*$", r"\1\2: [REDACTED]", txt)
        (out / f"exchange-{i + 1:02d}.txt").write_text(txt)
    page.screenshot(path=str(out / "04-http-logs-expanded.png"), full_page=True)
    log(f"captured {expanders.count()} exchanges")
    browser.close()
```
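The redaction matches header names at the start of a line, so a key rendered in any other shape would pass through. A small sketch that searches the text dumps for the literal key before they are shared; `leaked_files` is a hypothetical name:

```python
from pathlib import Path


def leaked_files(outdir: str, secret: str) -> list:
    """Hypothetical helper: names of .txt dumps that still contain the secret."""
    if not secret:
        # An empty string is a substring of everything, so refuse it.
        raise ValueError("secret must be non-empty")
    return sorted(
        path.name
        for path in Path(outdir).glob("*.txt")
        if secret in path.read_text(encoding="utf-8", errors="replace")
    )
```

An empty result from `leaked_files("out", os.environ["ANTHROPIC_API_KEY"])` clears the text files only; the PNG screenshots still need a look.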

## Gotchas

- The sidebar requires a non-empty API key for the Anthropic provider before it renders the chat. `ANTHROPIC_API_KEY` in the container env pre-fills it.
- Each Playwright run is a fresh Streamlit session, so the HTTP exchange log only contains that run's requests. Capture it in the same run.
- If `PYTEST_DISABLE_PLUGIN_AUTOLOAD` is set in your shell, the asyncio plugin is not loaded and `pytest` silently skips every async test. Run with `-p pytest_asyncio` or unset the variable.
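The two environment gotchas can be caught before a run. A minimal sketch, assuming the Anthropic provider; `preflight` and its messages are hypothetical:

```python
from typing import Mapping


def preflight(env: Mapping[str, str]) -> list:
    """Hypothetical helper: list environment problems that hide or block results."""
    problems = []
    # Assumes the Anthropic provider, which needs a key before the chat renders.
    if not env.get("ANTHROPIC_API_KEY", "").strip():
        problems.append("ANTHROPIC_API_KEY is empty: the chat will not render")
    if env.get("PYTEST_DISABLE_PLUGIN_AUTOLOAD"):
        problems.append("PYTEST_DISABLE_PLUGIN_AUTOLOAD is set: async tests will be skipped")
    return problems
```

Call `preflight(os.environ)` before `docker run`; an empty list means neither gotcha applies.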
